# Privacy Currency Watch

**Last verified: 2026-05-10.**

> **⚠️ Staleness check.** When a skill reads this file, it should check the last-verified date above first. If that date is more than 90 days old, treat the file as stale and verify each entry before relying on it. A stale watch list is worse than no watch list: it looks current while being wrong. If the file is stale, say: "The currency watch was last verified [date], [N] months ago. I'm using it as a checklist of areas to search, not as a source of current status." When you update any entry, also update the last-verified date at the top.
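
A minimal sketch of that check, assuming the header keeps the `Last verified: YYYY-MM-DD` form used above. The function names are hypothetical, and computing [N] as whole 30-day periods is an assumption, since the rule does not say how to count months.

```python
import re
from datetime import date
from typing import Optional

STALE_AFTER_DAYS = 90  # threshold from the staleness check


def last_verified(text: str) -> date:
    """Hypothetical helper: return the first last-verified date in the text."""
    match = re.search(r"Last verified: (\d{4}-\d{2}-\d{2})", text)
    if match is None:
        raise ValueError("no last-verified date found")
    return date.fromisoformat(match.group(1))


def staleness_notice(text: str, today: date) -> Optional[str]:
    """Hypothetical helper: return the warning if stale, otherwise None."""
    verified = last_verified(text)
    age_days = (today - verified).days
    if age_days <= STALE_AFTER_DAYS:  # stale means strictly more than 90 days
        return None
    months = age_days // 30  # assumption: a month is approximated as 30 days
    return (
        f"The currency watch was last verified {verified.isoformat()}, "
        f"{months} months ago. I'm using it as a checklist of areas to search, "
        "not as a source of current status."
    )
```

With a last-verified date of 2026-05-10, this sketch treats the file as current through 2026-08-08 (day 90) and as stale from 2026-08-09. A missing date raises an error instead of passing as current.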

Privacy law moves. Verify any effective date, threshold, or obligation before relying on it. The areas below are the most likely to have changed since model training.

## COPPA (16 CFR Part 312)

- **2025 Amendments: compliance deadline April 22, 2026.** Major changes: biometric identifiers and government-issued IDs are now "personal information"; separate verifiable parental consent is required for third-party disclosure tied to targeted advertising; a written information security program is mandatory; indefinite retention is prohibited.
- A plugin that knows only pre-2025 COPPA looks competent while being stale. Verify at the [FTC COPPA page](https://www.ftc.gov/legal-library/browse/rules/childrens-online-privacy-protection-rule-coppa).

## State privacy laws (comprehensive)

The map grows every year. As of May 2026, these states have comprehensive privacy laws in force or about to take effect: CA (CCPA/CPRA), VA, CO, CT, UT, IA, IN, TN, MT, OR, TX, FL, DE, NH, NJ, KY, MD, MN, NE, RI. Check the IAPP state law tracker for current effective dates and the most recent additions.

## Cross-border transfers

- **EU-US DPF** (Data Privacy Framework) in force since July 2023. Subject to "Schrems III" litigation; verify it's still valid before relying on it.
- **UK-US Data Bridge** in force since October 2023.
- **Swiss-US DPF** in force since September 2024.
- For any transfer that relies on an EU adequacy decision, check the European Commission's current adequacy list.

## FTC enforcement trends

- **FTC v. Humor Rainbow/OkCupid (March 2026):** Undisclosed sharing of user data with a third party for AI training as a §5 violation. Flag for any DPA or privacy policy review involving AI training pathways.
- Health data: FTC's expansive reading of the Health Breach Notification Rule (GoodRx, BetterHelp, Premom settlements). Verify current scope.
- Dark patterns: FTC's pattern of treating confusing consent flows as deceptive. Verify current enforcement posture.

## DSAR response timelines

CCPA: 45 days, plus a 45-day extension with notice. GDPR: 1 month, plus an extension of up to 2 months with notice. US states other than California vary, so verify the specific state's window. The plugin defaults may be out of date for the newest state laws.
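
A minimal sketch of the date arithmetic for these two windows. The function names are hypothetical. It assumes the clock starts on the date of receipt, counts CCPA days as calendar days, measures both extended deadlines from receipt, and falls back to the last day of the month when the target month is shorter. It does not model weekends, public holidays, or identity-verification steps.

```python
import calendar
from datetime import date, timedelta
from typing import Tuple


def add_months(start: date, months: int) -> date:
    """Hypothetical helper: same day number, `months` later."""
    index = start.month - 1 + months
    year, month = start.year + index // 12, index % 12 + 1
    # Assumption: clamp to the last day when the target month is shorter.
    day = min(start.day, calendar.monthrange(year, month)[1])
    return date(year, month, day)


def dsar_deadlines(regime: str, received: date) -> Tuple[date, date]:
    """Hypothetical helper: return (initial deadline, fully extended deadline).

    Assumption: both dates run from receipt, with no weekend or holiday roll.
    """
    if regime == "CCPA":
        return received + timedelta(days=45), received + timedelta(days=45 + 45)
    if regime == "GDPR":
        return add_months(received, 1), add_months(received, 1 + 2)
    # No fallback: other windows vary and must be looked up.
    raise ValueError(f"no default for {regime}; verify the specific window")
```

For a request received on 2026-01-31, the sketch gives 2026-03-17 and 2026-05-01 under CCPA, and 2026-02-28 and 2026-04-30 under GDPR. Any other regime raises an error so that an unverified window is never filled in with a default.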

## How to use this file

When a skill cites a privacy rule, effective date, or threshold, it should note: "Privacy law is moving — this may have changed since my training. Verify at [source]. See `references/currency-watch.md`."

**This file goes stale.** Current as of May 2026. Update when you notice drift.
